| Title | Description | Categories | Authors | Date |
| --- | --- | --- | --- | --- |
| Latency Optimization on the Claude API | Find the fastest agent configuration that still meets your accuracy bar by testing each of the Claude API's latency levers on a real eval. | Agent Patterns, Evals | Ben Lehrburger, Owen Zhang | Nov 2026 |
| Dreaming with a dynamic workflow | Build a small working dream for your agents. A Managed Agents dynamic workflow reads finished sessions, distills them into a wiki-style memory store that future sessions mount read-only, and can run every night from cron. | Claude Managed Agents, Agent Patterns | Brad Abrams | Nov 2026 |
| Review your agents' sessions for security issues with Claude | Build a review system for finished agent sessions. It turns Managed Agents sessions, Messages API logs, or Agent SDK logs into transcripts, flags what looks off in code, has Claude review each session in a Managed Agents dynamic workflow, and returns a ranked report with quoted evidence. | Claude Managed Agents, Cybersecurity, Agent Patterns | Brad Abrams | Oct 2026 |
| Trace Claude API requests and Managed Agents sessions with OpenTelemetry | Read the OpenTelemetry spans the Python SDK emits for Messages API requests, streams, tool-runner loops, and Managed Agents sessions, attribute by attribute. Then export to an OTLP backend and add a Console destination so the API's server-side spans join the same trace. | Observability, Claude Managed Agents | CJ Avilla | Oct 2026 |
| Multi-agent teams under latency pressure and budgets | Starter code for a lead-and-helpers agent team with a shared wall clock and two ways to make time matter: a time-matters sentence or a latency budget on the clock line. | Agent Patterns, Tools | Eric Loreaux | Sep 2026 |
| Build a scheduled repository reviewer | Build a scheduled, read-only review agent that resumes its session and returns schema-validated verdicts linking each review to the last. | Claude Agent SDK, Agent Patterns | Cody Anthony | Aug 2026 |
| Manage your organization with the Admin API | Invite users, create workspaces, audit API keys, provision service accounts, and read rate limits with client.beta.organization in the Python SDK. | Observability | CJ Avilla | Aug 2026 |
| Content policy enforcement with Claude | Compile a written content policy into deterministic JSON rules, extract typed fields from text and images, and produce auditable verdicts from a rule engine that never calls a model. | Agent Patterns, Tools, Multimodal | Aravind Singirikonda | Aug 2026 |
| Cost Optimization on the Claude API | An eval-driven guide to running agents on frontier models at production cost, applying the Claude API's cost levers one at a time. | Agent Patterns, Evals | Ben Lehrburger | Aug 2026 |
| Advisor: let a working agent consult a stronger model mid-turn | Add an advisor entry to a Managed Agents roster so a mid-tier working model can consult a more capable model inside a turn, read each consultation off the event stream, price it from the advisor thread's usage, and handle the redacted delivery arm. | Claude Managed Agents, Agent Patterns | CJ Avilla | Jul 2026 |
| Budgets: cap what a session can spend | Set an enforced list-cost budget on a Managed Agents session, watch spend accumulate through session.usage events, catch the budget_reached pause, and raise, lower, or remove the cap with sessions.update. | Claude Managed Agents, Observability | CJ Avilla | Jul 2026 |
| Skills: pick up a repo's .claude/skills automatically | Mount a GitHub repository so its root .claude/skills directory is discovered at session start and injected into the agent, watch the read-then-follow protocol when a request matches a skill description, and learn the layout and lifecycle rules. | Claude Managed Agents, Skills | CJ Avilla | Jul 2026 |
| Data residency: pin an agent's inference geography | Pin a Managed Agents agent to US-region inference with model.inference_geo, confirm the pin on a session, work with the workspace allowed_inference_geos policy, and override the geography for a single session with agent_with_overrides. | Claude Managed Agents, Tools | CJ Avilla | Jul 2026 |
| Orchestrate subagents at scale with dynamic workflows | Trigger a dynamic workflow from the Agent SDK to fact-check a report against source documents with parallel verifier and skeptic subagents. | Claude Agent SDK, Agent Patterns | Preston Tuggle, Jimmy Chan | Jul 2026 |
| Multiagent: watch a curriculum team work in real time | Stream a coordinator and its subagents live with per-thread event deltas, seed the session with initial_events, set model effort per agent, and update agents without the version round trip. | Claude Managed Agents, Observability | CJ Avilla | Jul 2026 |
| Orchestrator pattern: big models for planning, small models for execution | Two-model team economics via the multiagent config: a frontier orchestrator plans and synthesizes while cheap search workers do the token-heavy web reading in parallel threads, compared against a rigor-matched solo-frontier control with real bills. Covers per-thread usage.list_cost metering, cost attribution, and a session budget as the fan-out guardrail. | Claude Managed Agents | Brad Abrams | Jul 2026 |
| Reproduce Claude's agentic search benchmark scores in the Messages API | Build a Messages API harness that reproduces published DeepSearchQA and BrowseComp scores, using programmatic tool calling, server-side compaction, and task budgets. | Evals, Tools | Mengting Li | Jun 2026 |
| Fraud Review Agent with MongoDB Atlas and Claude Managed Agents | Bring MongoDB Atlas to a Claude Managed Agent as its retrieval engine, graph store, and system of record. Covers three credential-safe ways to connect, the four retrieval patterns (vector, full-text, reciprocal rank fusion, $graphLookup) as liftable building blocks, and a human-in-the-loop fraud-review agent that records decisions and an append-only audit trail in the same cluster. | Claude Managed Agents, RAG & Retrieval, Integrations, Tools | Mohammad Daoud Farooqi | Jun 2026 |
| Classifier fallback and billing for Claude Fable 5 | Detect safety classifier blocks on Fable 5 and fall back to Opus 4.8 with server-side or SDK-based client-side fallback, including streaming behavior and the new billing changes. | Responses | Alexander Bricken, Mahesh Murag, Mikaela Grace | Jun 2026 |
| Async multi-agent orchestration | Two async multi-agent patterns (a fixed N-agent team with peer messaging through a shared hub, and dynamically spawned async subagents) reduced to their bare messaging and lifecycle mechanics. | Agent Patterns | Paul Chen | Jun 2026 |
| Hosting your agent | Deploy the research agent from notebook 00 through three tiers of operational maturity (Docker, Modal, Kubernetes) with the same container image and HTTP interface at every tier. | Claude Agent SDK | Kevin Tang, Anav Sharma | May 2026 |
| Multiagent: coordinate a specialist team | Heterogeneous team via the multiagent coordinator config: a coordinator runs three specialists (web-search researcher, file-reading librarian, rules-based pricer) with scoped toolsets to assemble a sales proposal, plus an advisor entry the coordinator consults before writing. Covers the multiagent field, the thread_created / thread_message_received event types, and per-role tool scoping. | Claude Managed Agents, Tools | Mark Nowicki | May 2026 |
| Outcomes: agents that verify their own work | Build a grade-and-revise loop with Outcomes: a writer drafts a cited research brief, a stateless grader fetches every URL and checks every quote against a rubric, and feedback drives revisions until the brief passes. Covers user.define_outcome, the span.outcome_evaluation_* events, and how to write a rubric the grader can act on. | Claude Managed Agents, Evals | Mark Nowicki, Gagan Bhat | May 2026 |
| Build agents that remember your users | Give your Claude Managed Agents a Memory store so they learn and remember your users' preferences across multiple interactions. | Claude Managed Agents, Tools | Gagan Bhat | Apr 2026 |
| The vulnerability detection agent | Build a vulnerability-discovery agent with the Claude Agent SDK that threat-models a C target, hunts memory-safety bugs with built-in file tools, and triages findings into a structured report. | Claude Agent SDK, Cybersecurity | Eugene Yan | Apr 2026 |
| Build an SRE incident response agent with Claude Managed Agents | Wire Claude into your on-call flow: when an alert fires, the agent reads logs and runbooks, pinpoints the root cause, opens a fix PR, and waits for your approval before merging. | Claude Managed Agents, Observability | Gagan Bhat | Apr 2026 |
| Build a data analyst agent with Claude Managed Agents | Build an analyst that turns a CSV into a narrative HTML report with interactive charts, using a sandboxed environment and file mounting. | Claude Managed Agents, Tools | Charmaine Lee, Jess Yan | Apr 2026 |
| Build a Slack data analyst bot with Claude Managed Agents | Mention the bot with a CSV to get an analysis report in-thread, with multi-turn follow-ups on the same session. | Claude Managed Agents, Integrations | Charmaine Lee | Apr 2026 |
| Managed Agents tutorial: iterate on a failing test suite | Entry-point tutorial for the Claude Managed Agents API. Walks through agent / environment / session creation, file mounts, and the streaming event loop by getting an agent to fix three planted bugs in a calc.py package. | Claude Managed Agents, Tools | Paul Yang | Apr 2026 |
| Managed Agents tutorial: production setup | End-to-end production story for Managed Agents: vault-backed MCP credentials, the session.status_idled webhook pattern for human-in-the-loop without long-lived connections, the session.budget_reached webhook, inference_geo pinning for residency, and the resource lifecycle CRUD verbs. | Claude Managed Agents, Integrations | Paul Yang | Apr 2026 |
| Managed Agents tutorial: prompt versioning and rollback | Server-side prompt versioning: create v1, evaluate against a labelled test set, ship v2, detect a regression, and roll back by pinning sessions to version 1. Covers agents.update, version pinning on sessions.create, and where the review gate moves when prompts are not code. | Claude Managed Agents, Evals | Mark Nowicki | Apr 2026 |
| Threat intelligence enrichment agent | Build an agent that autonomously investigates IOCs by querying multiple threat intel sources, cross-referencing findings, mapping to MITRE ATT&CK, and producing structured reports for SIEM and SOAR integration. | Tools, Agent Patterns, Cybersecurity | Jannet Park | Apr 2026 |
| Building a session browser | List, read, rename, tag, and fork Agent SDK sessions on disk to build a conversation history sidebar without writing a transcript parser. | Claude Agent SDK, Agent Patterns | Qing Wang | Mar 2026 |
| Knowledge graph construction with Claude | Build knowledge graphs from unstructured text using Claude for entity extraction, relation mining, deduplication, and multi-hop graph querying. | RAG & Retrieval, Tools | Anthropic | Mar 2026 |
| Context engineering: memory, compaction, and tool clearing | Compare context engineering strategies for long-running agents and learn when each applies, what it costs, and how they compose. | Tools, Agent Patterns | Isabella He | Mar 2026 |
| Migrating from the OpenAI Agents SDK | Port an OpenAI Agents SDK app to the Claude Agent SDK, mapping each primitive (tools, guardrails, sessions, handoffs) through a single expense-approval agent example. | Claude Agent SDK, Agent Patterns | Preston Tuggle | Mar 2026 |
| The site reliability agent | Build an incident response agent with read-write MCP tools for autonomous diagnosis, remediation, and post-mortem documentation. | Claude Agent SDK, Agent Patterns | Ben Lehrburger, Isabella He | Feb 2026 |
| Session memory compaction | Manage long-running Claude conversations with instant session memory compaction using background threading and prompt caching. | Agent Patterns, Responses | Joe Shamon | Jan 2026 |
| Programmatic tool calling (PTC) | Reduce latency and token consumption by letting Claude write code that calls tools programmatically in the code execution environment. | Tools | Pedram Navid | Nov 2025 |
| Tool search with embeddings | Scale Claude applications to thousands of tools using semantic embeddings for dynamic tool discovery. | Tools, RAG & Retrieval | Henry Keetay | Nov 2025 |
| Automatic context compaction | Manage context limits in long-running agentic workflows by automatically compressing conversation history. | Tools, Agent Patterns | Pedram Navid | Nov 2025 |
| Low latency voice assistant with ElevenLabs | Build a low-latency voice assistant that combines Claude with ElevenLabs speech-to-text and text-to-speech. | Integrations | Adriaan Engelbrecht | Nov 2025 |
| Giving Claude a zoom tool for reading fine image detail | Give Claude a zoom tool that crops a region and magnifies it for detailed analysis of charts, documents, and diagrams. | Multimodal, Tools | Nadine Yasser, Brad Abrams | Nov 2025 |
| Prompting for frontend aesthetics | Guide to prompting Claude for distinctive, polished frontend designs that avoid generic aesthetics. | Responses, Skills | Prithvi Rajasekaran | Oct 2025 |
| Claude Skills for financial applications | Build financial dashboards and portfolio analytics using Claude's Excel, PowerPoint, and PDF skills. | Skills | Alex Notov | Oct 2025 |
| Building custom Skills for Claude | Create, deploy, and manage custom skills that extend Claude with specialized organizational workflows. | Skills | Alex Notov | Oct 2025 |
| Introduction to Claude Skills | Create documents, analyze data, and automate workflows with Claude's Excel, PowerPoint, and PDF skills. | Skills | Alex Notov | Oct 2025 |
| The one-liner research agent | Build an autonomous research agent using the Claude Code SDK with WebSearch. | Claude Agent SDK, Agent Patterns | Rodrigo Olivares, Jiri De Jonghe | Sep 2025 |
| The chief of staff agent | Build multi-agent systems with subagents, hooks, output styles, and plan mode features. | Claude Agent SDK, Agent Patterns | Rodrigo Olivares, Jiri De Jonghe | Sep 2025 |
| The observability agent | Connect agents to external systems via MCP servers for GitHub monitoring and CI workflows. | Claude Agent SDK, Agent Patterns | Rodrigo Olivares, Jiri De Jonghe | Sep 2025 |
| Tool evaluation | Run independent agent evaluations of tools in parallel, using tasks from evaluation task files. | Evals | Anthropic | Sep 2025 |
| Usage & cost Admin API cookbook | Programmatically access and analyze your Claude API usage and cost data via the Admin API. | Observability | Anthropic | Aug 2025 |
| Memory & context management with Claude | Build AI agents with persistent memory using Claude's memory tool and context editing. | Tools, Agent Patterns | Alex Notov | May 2025 |
| Speculative prompt caching | Reduce time-to-first-token by speculatively warming the cache while users formulate their queries. | Responses | Anthropic | May 2025 |
| Encouraging parallel tool calls with a batch tool | Use a batch tool meta-pattern to encourage Claude to make parallel tool calls in a single turn. | Tools | Anthropic | Mar 2025 |
| Extended thinking | Use Claude's extended thinking for transparent step-by-step reasoning with budget management. | Thinking | Alex Albert | Feb 2025 |
| Extended thinking with tool use | Combine extended thinking with tools for transparent reasoning during multi-step workflows. | Thinking, Tools | Alex Albert | Feb 2025 |
| Basic workflows | Three simple multi-LLM workflow patterns that trade cost or latency for improved performance. | Agent Patterns | Anthropic | Dec 2024 |
| Evaluator optimizer | Workflow pattern in which one LLM generates a response and another evaluates it in a feedback loop. | Agent Patterns, Evals | Anthropic | Dec 2024 |
| Orchestrator workers | A central LLM dynamically delegates tasks to worker LLMs and synthesizes their combined results. | Agent Patterns | Anthropic | Dec 2024 |
| Batch processing with Message Batches API | Process large volumes of Claude requests asynchronously in batches at a 50% cost reduction. | Responses | Alex Albert | Oct 2024 |
| Text to SQL with Claude | Convert natural language queries to SQL using RAG, chain-of-thought, and self-improvement techniques. | RAG & Retrieval | Mahesh Murag | Sep 2024 |
| Enhancing RAG with contextual retrieval | Improve RAG accuracy by adding context to chunks before embedding them, using prompt caching. | RAG & Retrieval | Anthropic | Sep 2024 |
| Finetuning Claude 3 Haiku on Bedrock | Step-by-step guide to finetuning Claude 3 Haiku on Amazon Bedrock for custom tasks. | Fine-Tuning | David Hershey | Aug 2024 |
| Generate synthetic test data for your prompt template | Generate synthetic test cases to evaluate and improve your Claude prompt templates. | Evals | Anthropic | Aug 2024 |
| Prompt caching through the Claude API | Cache and reuse prompt context, such as detailed instructions, for cost savings and faster responses. | Responses | Alex Albert | Aug 2024 |
| Summarization with Claude | Comprehensive guide to summarizing legal documents, covering evaluation and advanced techniques. | RAG & Retrieval, Responses | Alexander Bricken | Aug 2024 |
| Retrieval augmented generation | Build and optimize RAG systems with Claude using summary indexing and reranking techniques. | RAG & Retrieval | Anthropic | Jul 2024 |
| Classification with Claude | Build classification systems for insurance tickets with Claude using RAG and chain-of-thought. | RAG & Retrieval | Garvan Doyle | May 2024 |
| Tool choice | Control how Claude selects tools using the tool_choice parameter for forced or automatic selection. | Tools | Alex Albert | May 2024 |
| Using vision with tools | Combine Claude's vision with tools to extract structured data from images like nutrition labels. | Multimodal, Tools | Alex Albert | May 2024 |
| Sampling responses from Claude beyond the max tokens limit | Generate responses longer than the max_tokens limit using a prefill technique with message continuation. | Responses | Anthropic | May 2024 |
| Best practices for using vision with Claude | Tips and techniques for optimal image processing performance with Claude's vision capabilities. | Multimodal | Alex Albert | May 2024 |
| Note-saving tool with Pydantic and Anthropic tool use | Create validated tools using Pydantic models for type-safe Claude tool use interactions. | Tools | Alex Albert | Apr 2024 |
| Transcribe an audio file with Deepgram & use Anthropic to prepare interview questions! | Transcribe audio with Deepgram and use Claude to generate interview questions for preparation. | Integrations, Multimodal | john-vajda | Apr 2024 |
| Using the Wolfram Alpha LLM API as a tool with Claude | Integrate the Wolfram Alpha LLM API as a Claude tool for computational queries and answers. | Integrations, Tools | Alex Albert | Apr 2024 |
| Using a calculator tool with Claude | Provide Claude with a calculator tool for arithmetic operations and mathematical problem solving. | Tools | Alex Albert | Apr 2024 |
| Creating a customer service agent with client-side tools | Build a customer service chatbot with Claude using tools for customer lookup and order management. | Tools, Agent Patterns | Alex Albert | Apr 2024 |
| Extracting structured JSON using Claude and tool use | Extract structured JSON data from various inputs using Claude's tool use capabilities. | Responses, Tools | Alex Albert | Apr 2024 |
| Metaprompt | Prompt engineering tool that solves the blank-page problem by generating starting prompts for your tasks. | Responses | Anthropic | Mar 2024 |
| Citations | Enable Claude to provide detailed source citations for verification when answering document-based questions. | Responses, RAG & Retrieval | Anthropic | Mar 2024 |
| Claude RAG agents with LangChain v1 | Build RAG agents with Claude using LangChain v1's updated agent framework patterns. | Integrations, RAG & Retrieval, Agent Patterns | james-briggs | Mar 2024 |
| Summarizing web page content with Claude Haiku | Fetch web page content from a URL and summarize it with Claude Haiku. | RAG & Retrieval | Alex Albert | Mar 2024 |
| Using Haiku as a sub-agent | Analyze financial reports using Haiku sub-agents for extraction and Opus for synthesis. | Agent Patterns | Alex Albert | Mar 2024 |
| Multi-modal | Use LlamaIndex's Anthropic MultiModal LLM abstraction for image understanding and reasoning. | Integrations, Multimodal | Ravi Theja | Mar 2024 |
| How to build a RAG system using Claude and MongoDB | Build a chatbot RAG system with Claude and MongoDB, using tech news as the knowledge base. | Integrations, RAG & Retrieval | Richmond Alake | Mar 2024 |
| Building evals | Build robust evaluation systems to measure and improve Claude's performance on key metrics. | Evals | Alex Albert | Mar 2024 |
| Building a moderation filter with Claude | Build customizable content moderation filters by defining rules and categories in prompts. | Responses | Alex Albert | Mar 2024 |
| Prompting Claude for "JSON mode" | Get reliable JSON output from Claude using effective prompting techniques, without constrained sampling. | Responses | Alex Albert | Mar 2024 |
| How to make SQL queries with Claude | Generate SQL queries from natural language questions using Claude with database schema context. | RAG & Retrieval | Alex Albert | Mar 2024 |
| Getting started - how to pass images into Claude | Tutorial on passing images to the Claude API for vision-based text analysis. | Multimodal | Alex Albert | Mar 2024 |
| How to transcribe documents with Claude | Extract and structure unstructured text from images and PDFs using Claude's vision. | Multimodal | Alex Albert | Mar 2024 |
| Working with charts, graphs, and slide decks | Extract insights from charts, graphs, and presentations using Claude's vision analysis capabilities. | Multimodal | Alex Albert | Mar 2024 |
| Multi-document agents | Build RAG for large document collections using DocumentAgents with the ReAct Agent pattern. | Integrations, RAG & Retrieval, Agent Patterns | Ravi Theja | Mar 2024 |
| ReAct agent | Create ReAct agents with LlamaIndex for tool-based reasoning and action workflows. | Integrations, Agent Patterns, Tools | Ravi Theja | Mar 2024 |
| RAG pipeline with LlamaIndex | Build a basic RAG pipeline with LlamaIndex for document retrieval and question answering. | Integrations, RAG & Retrieval | Ravi Theja | Mar 2024 |
| RouterQuery engine | Route queries to different indices using the LlamaIndex RouterQueryEngine for multi-document search. | Integrations, RAG & Retrieval | Ravi Theja | Mar 2024 |
| SubQuestionQueryEngine | Decompose complex queries into sub-questions across multiple documents using this LlamaIndex engine. | Integrations, RAG & Retrieval | Ravi Theja | Mar 2024 |
| Retrieval-augmented generation using Pinecone | Connect Claude to the Pinecone vector database for retrieval-augmented generation and semantic search. | Integrations, RAG & Retrieval | Alex Albert | Feb 2024 |
| "Uploading" PDFs to Claude via the API | Process and summarize PDF documents using the Claude API with text extraction and encoding. | RAG & Retrieval | Anthropic | Aug 2023 |